# assistant-ui × Claude Managed Agents

A Next.js chat app. assistant-ui renders the whole interface, one Managed Agents session per conversation runs the analyst, and `lib/managed-agents/reducer.ts` folds each session's event log into the messages assistant-ui displays. The sidebar is the session list. There is no database. Needs Node 22+, `@anthropic-ai/sdk` 1.0 or later, and `@assistant-ui/react` 0.14.27 or later (for the `defineToolkit`/`Tools` API and approvals on `useExternalStoreRuntime`).
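
A minimal sketch of what "folds the event log into messages" means, not the contents of `reducer.ts`. `ChatMessage`, `textOf`, `reduceEvent`, and `foldEvents` are this sketch's own names; take the full event shapes from `/claude-api`.

```typescript
// Simplified event shapes; the real ones carry more fields.
type ContentBlock = { type: string; text?: string };

type SessionEvent =
  | { id: string; type: "user.message"; content: ContentBlock[] }
  | { id: string; type: "agent.message"; content: ContentBlock[] }
  | { id: string; type: "session.thread_created" };

// Hypothetical stand-in for the message type handed to assistant-ui.
type ChatMessage = { id: string; role: "user" | "assistant"; text: string };

// Join the text blocks of an event's content.
function textOf(content: readonly ContentBlock[]): string {
  return content
    .map((block) => (block.type === "text" ? (block.text ?? "") : ""))
    .join("");
}

// One step of the fold: never mutates its inputs.
function reduceEvent(
  messages: readonly ChatMessage[],
  event: SessionEvent,
): readonly ChatMessage[] {
  switch (event.type) {
    case "user.message":
      return [...messages, { id: event.id, role: "user", text: textOf(event.content) }];
    case "agent.message":
      return [...messages, { id: event.id, role: "assistant", text: textOf(event.content) }];
    default:
      // Events with no rendering branch leave the messages unchanged.
      return messages;
  }
}

// Replay: fold a stored log starting from an empty conversation.
function foldEvents(events: readonly SessionEvent[]): readonly ChatMessage[] {
  return events.reduce<readonly ChatMessage[]>(
    (messages, event) => reduceEvent(messages, event),
    [],
  );
}
```

In this shape a live stream calls `reduceEvent` once per incoming event and a reload calls `foldEvents` on the stored log, so both paths run the same code and the event log can stand in for a database.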

## When the user asks to set this up, get it working, or debug it

1. **Invoke `/claude-api` first.** It is the source of truth for every SDK call in `app/api/` and every field in `agents/` and `environments/` (agents, environments, sessions, events, files, resources). Don't guess field names; the beta surface moves.
2. **Read `./skill.md`** and walk the user through its Setup checklist step by step, then use its Gotchas and debugging table when something is off. It's written for exactly this.
3. **After the base app works, offer extensions.** Ask which (if any) they want. Make agent-side changes in `agents/spreadsheet-analyst.md`, then run a bare `ant apply --yes`, which publishes the edit as a new version that the next session picks up. Some extensions also need app code, as each entry notes:
   - **Multiagent red-team pass**: add a `multiagent: { type: "coordinator", agents: [...] }` roster so the analyst hands its numbers to a toolless reviewer. The handoff events (`session.thread_created`, `agent.thread_message_sent/received`) already arrive on the stream; the reducer currently ignores them, so this needs a rendering branch too.
   - **Memory store**: attach `resources: [{ type: "memory_store", ... }]` at session create so the analyst remembers per-dataset conventions across chats.
   - **MCP connector**: add an `mcp_servers` entry plus an `mcp_toolset`. MCP tools default to `always_ask`, so they trigger the existing approval gate with no extra work.
   - **`ask_user` human tool**: a custom tool whose card renders buttons and sends `user.custom_tool_result` when one is clicked (assistant-ui `addResult`), instead of auto-answering like `show_chart`.

   Pull exact shapes from the `/claude-api` skill's `shared/managed-agents-*.md` docs.
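
Two of these extensions change how the app handles events: the red-team pass needs a rendering branch for handoffs, and `ask_user` must hold its answer until a click. A rough sketch of both follows. The event type names and the tool names come from the list above; the function names, the `options` input, and the label strings are the sketch's own, and the full event shapes are in `/claude-api`.

```typescript
// The handoff events, trimmed to the fields this sketch reads.
type HandoffEvent =
  | { type: "session.thread_created"; agent_name: string }
  | { type: "agent.thread_message_sent" }
  | { type: "agent.thread_message_received"; from_agent_name: string };

// Hypothetical rendering branch: one line of UI text per handoff event.
function handoffLabel(event: HandoffEvent): string {
  switch (event.type) {
    case "session.thread_created":
      return `Started ${event.agent_name}`;
    case "agent.thread_message_sent":
      return "Sent a message to another thread";
    case "agent.thread_message_received":
      return `Message from ${event.from_agent_name}`;
  }
}

// A custom tool call and its result event, trimmed to what this sketch uses.
type CustomToolCall = { id: string; name: string; input: { options?: string[] } };
type CustomToolResult = {
  type: "user.custom_tool_result";
  custom_tool_use_id: string;
  content: { type: "text"; text: string }[];
};

function toResult(call: CustomToolCall, text: string): CustomToolResult {
  return {
    type: "user.custom_tool_result",
    custom_tool_use_id: call.id,
    content: [{ type: "text", text }],
  };
}

// show_chart is answered automatically; anything else
// (ask_user included) returns null and stays pending.
function answerOnArrival(call: CustomToolCall): CustomToolResult | null {
  return call.name === "show_chart"
    ? toResult(call, "Rendered to the user in the chat.")
    : null;
}

// Called from the card's click handler; rejects a choice never offered.
function answerFromClick(call: CustomToolCall, choice: string): CustomToolResult {
  if (!(call.input.options ?? []).includes(choice)) {
    throw new Error(`not an offered option: ${choice}`);
  }
  return toResult(call, choice);
}
```

Both tools produce the same result event here; the only difference is when it gets sent.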

## Commands

- `npm run dev`: serves the app on http://localhost:3000 (binds localhost only)
- `ant apply --yes agents environments`: one-time provisioning of the agent and environment into `claude-lock.json`. Needs ant 2.0 or later. Pass `--yes` because you have no terminal for its prompt. It authenticates through `ant auth login` or an exported `ANTHROPIC_API_KEY` and does not read `.env`.
- `npm run typecheck`: runs `tsc --noEmit`
- `npm run lint`: runs eslint (the copy-in `components/` are ignored on purpose)
- `npm test`: runs the reducer's golden-turn test; run it whenever the event mapping changes
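
A sketch of the idea behind a golden-turn test, not the repo's test file: fold a recorded turn and compare the result with a checked-in expectation. `checkGoldenTurn`, the toy reducer, and the fixture values are hypothetical, and the two purity checks are an addition the real test may not make.

```typescript
type Reducer<S, E> = (state: S, event: E) => S;

// Hypothetical harness: returns a list of problems (empty means pass).
// JSON.stringify is key-order sensitive, which is enough for a sketch.
function checkGoldenTurn<S, E>(
  reduce: Reducer<S, E>,
  initial: S,
  events: E[],
  expected: S,
): string[] {
  const problems: string[] = [];
  const fold = () =>
    JSON.stringify(events.reduce<S>((state, event) => reduce(state, event), initial));

  const eventsBefore = JSON.stringify(events);
  const first = fold();
  // Folding again from the same `initial` exposes state mutation or clock reads.
  const second = fold();

  if (first !== JSON.stringify(expected)) problems.push("output differs from golden");
  if (first !== second) problems.push("second fold differs from first");
  if (JSON.stringify(events) !== eventsBefore) problems.push("events were mutated");
  return problems;
}

// Toy reducer and made-up fixture, only to show the call shape.
const collect: Reducer<string[], { text: string }> = (state, event) => [
  ...state,
  event.text,
];
const problems = checkGoldenTurn(collect, [], [{ text: "hi" }], ["hi"]);
console.log(problems.length); // prints 0
```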

## Conventions

- Name the Anthropic SDK client `client` (`const client = new Anthropic()`), in code and in docs.
- Never use the "CMA" acronym. Write "Managed Agents" or "Claude Managed Agents", and spell it out in identifiers and file names.
- Every route under `app/api/sessions/[id]/` must pass the id through `ownedSession()` (`lib/owned-session.ts`) before touching the API. File downloads also check that the file belongs to that session. Don't add a session-less file route.
- Keep `lib/managed-agents/reducer.ts` pure: no fetch, no React, no clocks. Purity keeps it testable and keeps replay identical to the live stream.
- `components/assistant-ui/`, `components/ui/`, `hooks/`, and `lib/utils.ts` are assistant-ui copy-in components (`npx assistant-ui add ...`). Regenerate them rather than hand-editing; put quickstart UI in `components/tool-uis/` and `app/`.
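
The route convention above comes down to an order of checks, sketched here for a file download. `passesOwnershipGate` stands in for the `ownedSession()` check; it, `listSessionFileIds`, `readFile`, `downloadFile`, and the 404 responses are the sketch's own. Read `lib/owned-session.ts` for the real contract.

```typescript
type RouteResult = { status: number; body: string };

// Hypothetical dependencies, injected so the sketch runs without the SDK.
type RouteDeps = {
  // Stand-in for the ownedSession() check: false means the session is not ours.
  passesOwnershipGate: (id: string) => Promise<boolean>;
  listSessionFileIds: (sessionId: string) => Promise<string[]>;
  readFile: (fileId: string) => Promise<string>;
};

async function downloadFile(
  deps: RouteDeps,
  sessionId: string,
  fileId: string,
): Promise<RouteResult> {
  // First check: ownership, before any file lookup.
  const owned = await deps.passesOwnershipGate(sessionId);
  if (!owned) return { status: 404, body: "session not found" };

  // Second check: the file must belong to this session.
  const fileIds = await deps.listSessionFileIds(sessionId);
  if (!fileIds.includes(fileId)) return { status: 404, body: "file not found" };

  // Only now is the file content read.
  return { status: 200, body: await deps.readFile(fileId) };
}
```

A session-less file route would have no session to run the second check against, so any known file id would be downloadable.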
