# assistant-ui × Claude Managed Agents

A spreadsheet analyst in a chat window. [assistant-ui](https://www.assistant-ui.com/) is the whole frontend: the composer, the thread, the sidebar, the tool cards. One [Managed Agent](https://platform.claude.com/docs/en/managed-agents/overview) session per conversation is the whole backend: it holds the transcript, runs `bash` with pandas in a sandbox, and streams every step back as events. Drop in a CSV, ask a question, and approve each shell command inline before it runs.

```
sidebar ──▶ /api/sessions ────────────────────────────────▶ /v1/sessions (list, create, archive)
        ──▶ /api/sessions/{id}/events ────────────────────▶ /v1/sessions/{id}/events (replay)

thread  ──▶ /api/sessions/{id}/stream (SSE, opens first) ─▶ session event stream
        ──▶ /api/sessions/{id}/messages ──────────────────▶ user.message
                                                              │
        reducer folds every event into               ┌────────┴─────────┐
        ThreadMessageLike[]:                         │ analyst (opus)   │
          agent.message ─▶ streamed text             │ bash · pandas    │
          agent.tool_use ─▶ terminal / search /      │ web_search       │
                            file / diff card         │ show_chart       │
          status_idle{requires_action} ─▶ ┐          └──────────────────┘
                                          Allow/Deny gate on the bash card
        ──▶ /api/sessions/{id}/confirm ───────────────────▶ user.tool_confirmation
        ──▶ /api/sessions/{id}/files (upload) ────────────▶ Files API + resources.add
```

The only credential is Anthropic auth. After the one-time setup in [Quickstart](#quickstart), run `npm run dev`, open `localhost:3000`, and drag `sample_data/sales.csv` into the chat.

## Why this pairing

An agent app has two halves that rarely get built at the same time. The chat UI wants a message array to render and callbacks to fire: assistant-ui gives you the primitives (composer, thread, tool cards, an approval gate) and asks you to bring the runtime. The agent wants a durable place to think, a sandbox to run code, and a loop that survives your tab closing: Managed Agents gives you the session and asks you to bring the surface. Each ships the half the other doesn't.

The join is one file. [`lib/managed-agents/reducer.ts`](lib/managed-agents/reducer.ts) is a pure function from a session's event log to assistant-ui's message model, and the same function runs over stored history and the live stream, so an old chat and a running one can never render differently. assistant-ui's `useExternalStoreRuntime` takes the folded array; its `useRemoteThreadListRuntime` takes the session list as the sidebar. There is no database anywhere in the app, because sessions already are one.
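
A minimal sketch of why one pure fold keeps history and the live stream in agreement. The event and message shapes are trimmed, and `fold`, `replay`, and `resume` are hypothetical names; the real reducer handles many more event types.

```typescript
// Trimmed shapes: real session events carry more fields.
type TextBlock = { type: "text"; text: string };

type SessionEvent =
  | { type: "user.message" | "agent.message"; id: string; content: TextBlock[] }
  | { type: "agent.tool_use"; id: string; name: string; input: Record<string, unknown> };

type Part =
  | { type: "text"; text: string }
  | { type: "tool-call"; toolCallId: string; toolName: string; args: Record<string, unknown> };

type Message = { role: "user" | "assistant"; content: Part[] };

const textOf = (blocks: TextBlock[]): string => blocks.map((block) => block.text).join("");

// Hypothetical pure step: never mutates its input, so equal logs give equal output.
function fold(messages: Message[], event: SessionEvent): Message[] {
  if (event.type === "user.message") {
    return [...messages, { role: "user", content: [{ type: "text", text: textOf(event.content) }] }];
  }
  const part: Part =
    event.type === "agent.tool_use"
      ? { type: "tool-call", toolCallId: event.id, toolName: event.name, args: event.input }
      : { type: "text", text: textOf(event.content) };
  const last = messages[messages.length - 1];
  // Consecutive agent events accumulate into a single assistant message.
  if (last?.role === "assistant") {
    return [...messages.slice(0, -1), { ...last, content: [...last.content, part] }];
  }
  return [...messages, { role: "assistant", content: [part] }];
}

// Opening an old chat: fold the stored log from scratch.
const replay = (log: SessionEvent[]): Message[] => log.reduce<Message[]>(fold, []);

// A running chat: keep folding live events on top of the replayed state.
const resume = (stored: SessionEvent[], live: SessionEvent[]): Message[] =>
  live.reduce<Message[]>(fold, replay(stored));
```

Wherever the log is cut between stored and live events, `resume` produces the same array as replaying the whole log.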

The event log carries more than text, and this is where assistant-ui earns its place. A `web_search` result is a structured list of sources, so it renders as source cards. An `edit` is an `old_string`/`new_string` pair, so it renders as a diff. And an `always_ask` tool call is a session that has *stopped and is waiting for a click*, which is exactly what assistant-ui's approval gate is for.
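
As one example of structure turning into UI, here is a rough sketch of an `old_string`/`new_string` pair becoming unified-diff text. `toUnifiedDiff` is hypothetical, and the hunk is a plain whole-snippet replacement rather than a line-matching diff.

```typescript
// `file_path` names the edited file; the two strings are the `edit` tool's pair.
type EditInput = { file_path: string; old_string: string; new_string: string };

// Split into lines, ignoring one trailing newline; an empty string has no lines.
const toLines = (s: string): string[] => (s === "" ? [] : s.replace(/\n$/, "").split("\n"));

// Hunk ranges are relative to the snippet, since the pair carries no line numbers.
const hunkRange = (count: number): string => (count === 0 ? "0,0" : `1,${count}`);

// Hypothetical helper: removes every old line, then adds every new line.
function toUnifiedDiff({ file_path, old_string, new_string }: EditInput): string {
  const before = toLines(old_string);
  const after = toLines(new_string);
  return [
    `--- ${file_path}`,
    `+++ ${file_path}`,
    `@@ -${hunkRange(before.length)} +${hunkRange(after.length)} @@`,
    ...before.map((line) => `-${line}`),
    ...after.map((line) => `+${line}`),
  ].join("\n");
}
```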

## Sessions are the thread list

Most chat apps grow a conversations table on day two. This one asks the Managed Agents API instead:

- **The sidebar** is a `RemoteThreadListAdapter` ([`session-list-adapter.ts`](lib/managed-agents/session-list-adapter.ts)) over `client.beta.sessions.list()`, filtered to sessions this quickstart created (a `metadata` tag). Thread id and session id are the same string.
- **New chat** calls `sessions.create()` from the adapter's `initialize()`, which assistant-ui invokes on the first message. The first message then retitles the session server-side, so the sidebar and the Anthropic Console show the same name.
- **Opening an old chat** replays `sessions.events.list()` through the reducer. Tool calls, approvals, denials, the chart: all rebuilt from the log, so nothing can be stale. Kill the server, restart, reload: every conversation comes back, because none of them was ever stored on this server.
- **Archive and delete** are the sidebar's dropdown, mapped onto `sessions.archive()` and `sessions.delete()`.
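
The mapping above can be sketched as a thin adapter. `SessionsApi` is a hypothetical stand-in for the session list, create, archive, and delete calls, with its own trimmed field names, and the tag is the quickstart's `metadata.quickstart="assistant-ui"`; check `RemoteThreadListAdapter` for the exact shape assistant-ui expects.

```typescript
// The sketch's own shapes, trimmed to what the sidebar needs.
type SessionSummary = { id: string; title?: string; metadata: Record<string, string>; archived: boolean };
type ThreadEntry = { remoteId: string; title: string; status: "regular" | "archived" };

// Hypothetical wrapper over the session calls.
interface SessionsApi {
  list(): Promise<SessionSummary[]>;
  create(metadata: Record<string, string>): Promise<SessionSummary>;
  archive(id: string): Promise<void>;
  delete(id: string): Promise<void>;
}

// The metadata tag marking sessions this quickstart created.
const TAG_KEY = "quickstart";
const TAG_VALUE = "assistant-ui";

function makeThreadList(api: SessionsApi) {
  return {
    // The sidebar is the tagged subset of the session list.
    async list(): Promise<ThreadEntry[]> {
      const sessions = await api.list();
      return sessions
        .filter((s) => s.metadata[TAG_KEY] === TAG_VALUE)
        .map((s): ThreadEntry => ({
          remoteId: s.id, // thread id and session id are the same string
          title: s.title ?? "New chat",
          status: s.archived ? "archived" : "regular",
        }));
    },
    // Runs on the first message; tags the session so list() finds it later.
    async initialize(): Promise<string> {
      const created = await api.create({ [TAG_KEY]: TAG_VALUE });
      return created.id;
    },
    archive: (id: string) => api.archive(id),
    delete: (id: string) => api.delete(id),
  };
}
```

The adapter keeps no state of its own, so a restart has nothing to lose.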

Because a session id arrives from the browser and becomes an API path parameter, every route under `/api/sessions/[id]` first passes it through [`ownedSession()`](lib/owned-session.ts): the id must parse, resolve, belong to this quickstart's agent, carry our metadata tag, and not be archived. Files never exist outside a session either: uploads post to `/api/sessions/[id]/files` and downloads check the file id against that session's own file set before a byte moves. The server key can see the whole workspace; the gate is what keeps a guessed id from reading it.
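
A minimal sketch of those five checks in order, not the actual `ownedSession()`. The id pattern, the field names, and the `lookup` callback are the sketch's own; the tag is the quickstart's `metadata.quickstart="assistant-ui"`.

```typescript
// The sketch's own shape for a resolved session.
type Session = { id: string; agentId: string; metadata: Record<string, string>; archived: boolean };

// The sketch's own id pattern: rejects slashes and dots, so an id cannot rewrite the API path.
const SESSION_ID = /^[A-Za-z0-9_-]+$/;

// Hypothetical gate: returns the session only when every check passes.
async function checkOwnership(
  rawId: string,
  agentId: string,
  lookup: (id: string) => Promise<Session | null>,
): Promise<Session | null> {
  if (!SESSION_ID.test(rawId)) return null; // must parse, before any API call
  const session = await lookup(rawId);
  if (!session) return null; // must resolve
  if (session.agentId !== agentId) return null; // must belong to our agent
  if (session.metadata["quickstart"] !== "assistant-ui") return null; // must carry the tag
  if (session.archived) return null; // must not be archived
  return session;
}
```

Returning the same `null` for every failure lets a route answer all of them identically, so a caller can't tell a foreign session from a missing one.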

## The approval gate

The agent's toolset sets `bash` to `permission_policy: always_ask` ([`agents/spreadsheet-analyst.md`](agents/spreadsheet-analyst.md)). When the analyst reaches for the shell, the session doesn't run the command. It emits the `agent.tool_use`, then parks:

```
session.status_idle { stop_reason: { type: "requires_action", event_ids: ["sevt_..."] } }
```
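
That stop reason is enough to work out which calls are still waiting for a click. A minimal sketch with trimmed event shapes, where custom tool calls are logged as `agent.custom_tool_use` and so are left out; `pendingApprovals` is a hypothetical helper.

```typescript
// Trimmed event shapes.
type LogEvent =
  | { type: "agent.tool_use" | "agent.mcp_tool_use"; id: string }
  | { type: "session.status_idle"; stop_reason: { type: string; event_ids?: string[] } }
  | { type: "user.tool_confirmation"; tool_use_id: string };

// Hypothetical helper: ids of tool-use events that still need Allow or Deny.
function pendingApprovals(log: LogEvent[]): string[] {
  const toolUses = new Set<string>();
  const pending = new Set<string>();
  for (const event of log) {
    switch (event.type) {
      case "agent.tool_use":
      case "agent.mcp_tool_use":
        toolUses.add(event.id);
        break;
      case "session.status_idle":
        // The latest idle event wins; any other stop reason closes the gate.
        pending.clear();
        if (event.stop_reason.type === "requires_action") {
          for (const id of event.stop_reason.event_ids ?? []) {
            // Skip other ids, such as agent.custom_tool_use calls, which take a result instead.
            if (toolUses.has(id)) pending.add(id);
          }
        }
        break;
      case "user.tool_confirmation":
        pending.delete(event.tool_use_id);
        break;
    }
  }
  return Array.from(pending);
}
```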

The reducer stamps `approval: { id }` onto that tool-call part and sets the message status to `requires-action`, which is all assistant-ui needs to render the gate. The terminal card shows the exact command with Allow and Deny under it; Deny takes an optional note. The click becomes:

```json
{ "type": "user.tool_confirmation", "tool_use_id": "sevt_...", "result": "deny",
  "deny_message": "Not on this box." }
```

The `tool_use_id` is the *event* id of the `agent.tool_use`, the same id listed in `event_ids`. Confirmations are batched into one send: two clicks in quick succession go out together, because racing sends can be rejected while the session is resuming. A denial reaches the agent as the tool's result, so it adjusts instead of retrying. Reload with the gate open and the buttons come back exactly where they were: the pending request is in the log, not in browser state.
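
One way to batch is a short collection window plus serialized sends. This is a sketch under assumptions, not the session controller's code: `makeBatcher`, the `send` callback, and the 50 ms window are hypothetical.

```typescript
type Confirmation = {
  type: "user.tool_confirmation";
  tool_use_id: string;
  result: "allow" | "deny";
  deny_message?: string;
};

// Hypothetical batcher; the 50 ms default window is an assumption.
function makeBatcher(send: (batch: Confirmation[]) => Promise<void>, windowMs = 50) {
  let queue: Confirmation[] = [];
  let flush: Promise<void> | null = null;
  let inFlight: Promise<void> = Promise.resolve();

  return (confirmation: Confirmation): Promise<void> => {
    queue.push(confirmation);
    if (!flush) {
      // The first click opens the window; later clicks join the same queue.
      flush = new Promise<void>((resolve) => setTimeout(resolve, windowMs)).then(() => {
        const batch = queue;
        queue = [];
        flush = null;
        // Wait for the previous send to settle so two sends never race.
        const sent = inFlight.then(() => send(batch));
        inFlight = sent.catch(() => {});
        return sent;
      });
    }
    return flush;
  };
}
```

Every click in a window shares one promise, so a failed send reaches each card that contributed to it.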

Match the policy to the surface. `always_ask` belongs here because there is a human at a keyboard to answer it; a scheduled or headless deployment wants `always_allow` (or bash off), or the session parks forever waiting for a click that never comes.

## Token streaming and reasoning

The live tail (the SSE stream) opens with `event_deltas: ["agent.message", "agent.thinking"]`. As the model writes, the session sends `event_start`, then `event_delta` text fragments, then the complete, buffered `agent.message` it would send even without previews. The reducer folds the fragments into the text part and reconciles when the buffered event lands (a preview is always a verbatim prefix of its final message). Previews are best-effort and never persisted, so an organization without the streaming gate runs the same code path and gets replies whole.
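
A minimal sketch of that reconciliation. All three events carry the same id, in `event.id` on `event_start`, `event_id` on `event_delta` and `id` on the buffered `agent.message`; a delta's fragment is in `delta.content.text`. `applyStreamEvent` is illustrative and handles messages with a single text block, so it ignores `delta.index`.

```typescript
// Payloads trimmed to the fields used here, keyed by the shared event id.
type TextBlock = { type: "text"; text: string };
type StreamEvent =
  | { type: "event_start"; event: { type: "agent.message" | "agent.thinking"; id: string } }
  | { type: "event_delta"; event_id: string; delta: { type: "content_delta"; content: TextBlock } }
  | { type: "agent.message"; id: string; content: TextBlock[] };

type TextPart = { text: string; final: boolean };
type TextParts = Record<string, TextPart>;

// Hypothetical pure step over the streamed text parts.
function applyStreamEvent(parts: TextParts, event: StreamEvent): TextParts {
  // The buffered message is authoritative and replaces any preview.
  if (event.type === "agent.message") {
    const text = event.content.map((block) => block.text).join("");
    return { ...parts, [event.id]: { text, final: true } };
  }
  // agent.thinking previews are start-only and carry no text.
  if (event.type === "event_start" && event.event.type !== "agent.message") return parts;
  const id = event.type === "event_start" ? event.event.id : event.event_id;
  const current = parts[id] ?? { text: "", final: false };
  // A straggling preview must not alter a finished message.
  if (current.final) return parts;
  const text = event.type === "event_delta" ? current.text + event.delta.content.text : current.text;
  return { ...parts, [id]: { text, final: false } };
}
```

With no previews at all, only the first branch runs and the result is the same.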

`agent.thinking` is a progress signal with no reasoning text in the current API, so it renders as an empty reasoning part: assistant-ui's chain-of-thought group shows "thinking" activity without the app inventing content. Don't promise streamed reasoning text; the API doesn't send it.

## Tool cards

Every tool the analyst can call has a card, registered as a render-only assistant-ui toolkit in [`components/tool-uis/`](components/tool-uis/) (no client `execute`, no build plugin):

| Tool | Card |
|---|---|
| `bash` | terminal: `$ command`, the approval gate, then stdout (error output in red) |
| `web_search` | the query as a chip, `search_result` blocks as source cards |
| `web_fetch` | the URL, then a preview of what came back |
| `read` / `write` / `glob` / `grep` | path or pattern, with collapsible output |
| `edit` | `old_string` → `new_string` as a unified diff (assistant-ui's `DiffViewer`) |
| `show_chart` | a custom, client-executed tool: an inline SVG chart |
| anything else | `ToolFallback` (MCP tools, other custom tools) |

`show_chart` is the one *custom* tool. Managed Agents doesn't run it: the session parks on it, the card draws the chart from the tool's input, and the session controller answers with a `user.custom_tool_result` ("Rendered to the user in the chat.") so the agent continues. Custom tools take a *result*, never a confirmation; sending `user.tool_confirmation` for one returns a 400.
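
A discriminated union can keep that mix-up out of the code entirely. In this sketch `ParkedCall` and `replyFor` are hypothetical, and the `custom_tool_use_id` and `content` fields are assumptions about the result event's shape.

```typescript
// Hypothetical: the two reasons a session can be parked on a tool call.
type ParkedCall =
  | { kind: "gated"; eventId: string; result: "allow" | "deny" }
  | { kind: "custom"; eventId: string; resultText: string };

type Reply =
  | { type: "user.tool_confirmation"; tool_use_id: string; result: "allow" | "deny" }
  | {
      type: "user.custom_tool_result";
      custom_tool_use_id: string; // assumed field name
      content: { type: "text"; text: string }[]; // assumed field name and shape
    };

// Gated tools get a confirmation; custom tools get a result.
function replyFor(call: ParkedCall): Reply {
  if (call.kind === "gated") {
    return { type: "user.tool_confirmation", tool_use_id: call.eventId, result: call.result };
  }
  return {
    type: "user.custom_tool_result",
    custom_tool_use_id: call.eventId,
    content: [{ type: "text", text: call.resultText }],
  };
}
```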

## Attachments become session files

Dropping a CSV on the composer runs the attachment adapter ([`attachments.ts`](lib/managed-agents/attachments.ts)): it awaits `initialize()` so a session exists, uploads the file to the Files API, and mounts it read-only into the sandbox (`sessions.resources.add`, landing under `/mnt/session/uploads/`), all before the message is sent. The message only tells the analyst where the file is, and the mounted file appears as a chip on the thread.
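
The ordering is the part that matters, since each step needs the previous step's output. A minimal sketch, using a hypothetical `AttachmentSteps` interface in place of the real routes, with the file mounted at `/mnt/session/uploads/<file_id>/<name>`.

```typescript
// Hypothetical wrappers around the real calls.
interface AttachmentSteps {
  initialize(): Promise<string>; // resolves to a session id
  upload(sessionId: string, filename: string, bytes: Uint8Array): Promise<string>; // resolves to a file id
  mount(sessionId: string, fileId: string, mountPath: string): Promise<void>;
  send(sessionId: string, text: string): Promise<void>;
}

// Each await must finish first: the agent never hears about an unmounted file.
async function sendWithAttachment(
  steps: AttachmentSteps,
  filename: string,
  bytes: Uint8Array,
  question: string,
): Promise<void> {
  const sessionId = await steps.initialize();
  const fileId = await steps.upload(sessionId, filename, bytes);
  const mountPath = `/mnt/session/uploads/${fileId}/${filename}`;
  await steps.mount(sessionId, fileId, mountPath);
  // The announced path is the same string as the mounted path; the wording here is illustrative.
  await steps.send(sessionId, `${question}\n\nAttached file: ${mountPath}`);
}
```

If the upload or mount throws, the message is never sent.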

Deliverables the analyst writes to `/mnt/session/outputs/` are meant to come back through `files.list({ scope_id })` as download chips. That query parameter is newer than the rest of the API and is not enabled on every organization yet; where it isn't, the call returns `400 unknown field scope_id`, [`session-files.ts`](lib/managed-agents/session-files.ts) catches it, and you get the upload chips without the download chips. The route and the membership check are written to the documented shape, so the chips light up the day the parameter reaches your org.
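
A sketch of that fallback, assuming the thrown error exposes `status` and `message`. `listOutputs`, `isScopeUnsupported`, and the `listByScope` callback (standing in for `files.list({ scope_id })`) are hypothetical.

```typescript
// Assumed, trimmed file shape.
type SessionFile = { id: string; filename: string };

// Assumes the error carries an HTTP `status` and a `message`.
function isScopeUnsupported(err: unknown): boolean {
  const e = err as { status?: number; message?: string } | null | undefined;
  return e?.status === 400 && (e.message ?? "").includes("unknown field scope_id");
}

// Hypothetical wrapper: no download chips where the parameter isn't enabled.
async function listOutputs(
  listByScope: (sessionId: string) => Promise<SessionFile[]>,
  sessionId: string,
): Promise<SessionFile[]> {
  try {
    return await listByScope(sessionId);
  } catch (err) {
    if (isScopeUnsupported(err)) return [];
    throw err; // auth, network, and other 400 errors still surface
  }
}
```

Matching this one error, rather than every 400, keeps real failures from looking like an empty outputs folder.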

## Quickstart

```bash
cd managed-agents/assistant-ui
npm install
claude
```

Then ask: **"walk me through setting this up."** Claude reads [`skill.md`](./skill.md) and drives the whole thing. Or by hand:

```bash
ant auth login                  # or export ANTHROPIC_API_KEY (and put it in .env for the app)
ant apply agents environments   # one-time: one agent + one environment, IDs recorded in claude-lock.json
npm run dev                     # open http://localhost:3000, drop in sample_data/sales.csv
```

[`ant apply`](https://platform.claude.com/docs/en/cli-sdks-libraries/cli/apply) needs the [`ant` CLI](https://platform.claude.com/docs/en/cli-sdks-libraries/cli/quickstart) 2.0 or later (`brew install anthropics/tap/ant`). It reads the agent from [`agents/spreadsheet-analyst.md`](agents/spreadsheet-analyst.md), whose frontmatter holds the model and tools and whose prose is the system prompt, and the sandbox from [`environments/spreadsheet-analyst.yaml`](environments/spreadsheet-analyst.yaml). It shows the plan, creates both once you approve, and records their IDs in `claude-lock.json`, which the app reads.

To change the agent, edit its file and run a bare `ant apply`: that publishes a new version of the same agent, and the next session uses it. This repository ignores `claude-lock.json`, since every reader creates their own resources. In a project of your own, commit it.

Try: *"Summarize this file, then chart revenue by month."* You'll see a file card, a search or two if you ask it to cross-check, an Allow/Deny gate on every `bash` command, and a chart card.

Token previews (`event_deltas`) are part of the 2026-07-01 Managed Agents update and are gated per organization. Without the streaming gate everything still works and replies arrive whole instead of streaming.

## Files

| Path | What it does |
|---|---|
| `agents/spreadsheet-analyst.md` | The agent for `ant apply`: model, tools (bash `always_ask`, the `show_chart` custom tool), system prompt |
| `environments/spreadsheet-analyst.yaml` | Its sandbox: cloud, open networking, pandas preinstalled |
| `lib/managed-agents/reducer.ts` | The bridge: event log → messages (pure, unit-tested) |
| `lib/managed-agents/session-controller.ts` | Per-session replay + live tail + send/confirm/interrupt, batched approvals |
| `lib/managed-agents/session-list-adapter.ts` | The sidebar's `RemoteThreadListAdapter` over the session list |
| `lib/managed-agents/runtime-provider.tsx` | `useRemoteThreadListRuntime` + per-session `useExternalStoreRuntime` |
| `lib/managed-agents/attachments.ts` | Composer attachments → Files API upload + sandbox mount |
| `lib/owned-session.ts` | The session ownership gate every route goes through |
| `app/api/sessions/**` | Route handlers: list/create/replay/tail/messages/confirm/files/interrupt |
| `components/tool-uis/` | The tool cards and the approval bar |
| `components/assistant-ui/`, `components/ui/` | assistant-ui copy-in components (see `components/NOTICE.md`) |
| `app/assistant.tsx` | Sidebar + thread + toolkit + suggestions, composed |
| `skill.md` | Setup walkthrough, gotchas, debugging |

Runtime is Node 22 with Next.js 16 (App Router). `@anthropic-ai/sdk` needs 0.109.0 or later: that release is the first with `event_deltas` and the session event helpers. `@assistant-ui/react` 0.14.27 is the first line with the `defineToolkit` / `Tools` API and the approval gate on `useExternalStoreRuntime`; the copy-in components under `components/` were generated against it (`npx assistant-ui add ...`) and are MIT-licensed by AgentbaseAI Inc.
