# Third-party components

`components/assistant-ui/`, `components/ui/`, `components/icons/`, `hooks/`, and
`lib/utils.ts` are assistant-ui's copy-in components, added the same way any
assistant-ui app adds them (`npx assistant-ui@latest add thread thread-list ...`).
Regenerate or extend them with that command rather than treating them as part
of this quickstart's own source.

These components are distributed under the MIT license:

```
MIT License

Copyright (c) 2025 AgentbaseAI Inc.

Permission is hereby granted, free of charge, to any person obtaining a copy
of this software and associated documentation files (the "Software"), to deal
in the Software without restriction, including without limitation the rights
to use, copy, modify, merge, publish, distribute, sublicense, and/or sell
copies of the Software, and to permit persons to whom the Software is
furnished to do so, subject to the following conditions:

The above copyright notice and this permission notice shall be included in all
copies or substantial portions of the Software.

THE SOFTWARE IS PROVIDED "AS IS", WITHOUT WARRANTY OF ANY KIND, EXPRESS OR
IMPLIED, INCLUDING BUT NOT LIMITED TO THE WARRANTIES OF MERCHANTABILITY,
FITNESS FOR A PARTICULAR PURPOSE AND NONINFRINGEMENT. IN NO EVENT SHALL THE
AUTHORS OR COPYRIGHT HOLDERS BE LIABLE FOR ANY CLAIM, DAMAGES OR OTHER
LIABILITY, WHETHER IN AN ACTION OF CONTRACT, TORT OR OTHERWISE, ARISING FROM,
OUT OF OR IN CONNECTION WITH THE SOFTWARE OR THE USE OR OTHER DEALINGS IN THE
SOFTWARE.
```

The quickstart's own code (`app/`, `lib/` except `lib/utils.ts`, `setup/`, and
`components/tool-uis/`) follows the license at the repository root.
