# Setup tips and tricks: assistant-ui × Claude Managed Agents

Things that aren't obvious from the docs and tend to cost debugging time. If you're Claude driving setup for a user, walk the **Setup checklist** and use the rest for reference when something looks off.

---

## Mental model

### The session is the state
There is no database, no message store, no in-memory transcript. The sidebar is `sessions.list()`, an old chat is `sessions.events.list()` replayed, and the live chat is the same reducer folding the tail. If you catch yourself adding a table "just to remember the conversations," you're re-implementing what the session already is. Restart the dev server mid-conversation and reload: the transcript comes back, because it never lived here.
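
A minimal sketch of "one fold for both sources", assuming every event carries a unique `id` that can be used to skip repeats where history and tail overlap. The event shape, `Transcript`, and `fold` are hypothetical simplifications, not this quickstart's code.

```typescript
// Assumed, simplified event shape; real events carry more fields.
type SessionEvent = { id: string; text: string };
type Transcript = { seen: string[]; lines: string[] };

const emptyTranscript: Transcript = { seen: [], lines: [] };

// Hypothetical fold, used for both replayed history and the live tail.
function fold(start: Transcript, events: SessionEvent[]): Transcript {
  return events.reduce<Transcript>((state, e) => {
    if (state.seen.includes(e.id)) return state; // already applied: skip it
    return { seen: [...state.seen, e.id], lines: [...state.lines, e.text] };
  }, start);
}

const first = { id: "sevt_1", text: "Summarize the sheet" };
const second = { id: "sevt_2", text: "Reading it now" };
const third = { id: "sevt_3", text: "Here is the summary" };

// Live tab: replay history, then fold a tail that overlaps it by one event.
const liveView = fold(fold(emptyTranscript, [first, second]), [second, third]);
// Reloaded tab: replay the whole log from scratch.
const reloadedView = fold(emptyTranscript, [first, second, third]);
```

`liveView` and `reloadedView` end up identical, which is the property that makes a local store unnecessary.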

### One pure function joins the two products
`lib/managed-agents/reducer.ts` maps events to assistant-ui messages and knows nothing about React or fetch. Every rendering question ("why is the gate not showing", "why did the text duplicate") is answered by which branch of `applyEvent` handled which event. The unit test (`npm test`) folds the golden turn from the wire protocol; when the mapping changes, change the test first.
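
To show the shape of such a mapping and of a golden-turn test, here is a toy stand-in for `applyEvent`. The part shapes and `toyApplyEvent` itself are simplified for illustration; the real reducer handles far more cases.

```typescript
// Trimmed event union.
type AgentEvent =
  | { type: "agent.thinking"; id: string }
  | { type: "agent.tool_use"; id: string; name: string }
  | { type: "agent.message"; id: string; content: { type: "text"; text: string }[] };

// Simplified message-part shapes, loosely modeled on assistant-ui parts.
type Part =
  | { type: "reasoning"; text: string }
  | { type: "tool-call"; toolCallId: string; toolName: string }
  | { type: "text"; text: string };

// Hypothetical pure reducer: one branch per event type, no React, no fetch.
function toyApplyEvent(parts: Part[], e: AgentEvent): Part[] {
  switch (e.type) {
    case "agent.thinking":
      return [...parts, { type: "reasoning", text: "" }]; // signal only, no content
    case "agent.tool_use":
      return [...parts, { type: "tool-call", toolCallId: e.id, toolName: e.name }];
    case "agent.message":
      return [...parts, { type: "text", text: e.content.map((c) => c.text).join("") }];
  }
}

// A test only needs a list of events and the parts it should fold into.
const goldenTurn: AgentEvent[] = [
  { type: "agent.thinking", id: "sevt_1" },
  { type: "agent.tool_use", id: "sevt_2", name: "bash" },
  { type: "agent.message", id: "sevt_3", content: [{ type: "text", text: "Done." }] },
];
const foldedParts = goldenTurn.reduce<Part[]>(toyApplyEvent, []);
```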

### Stream first, then send
A Managed Agents stream only delivers events emitted after it attaches. The browser opens `/api/sessions/[id]/stream` before it posts a message, and keeps that one tail open across turns and across the pause while an approval waits. `session-controller.ts` enforces this order; don't move the send in front of the attach.
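
One way to enforce that order, as a sketch: `SessionTransport` and `createSender` are hypothetical, and `attachTail` is assumed to resolve only once the SSE connection is actually open.

```typescript
// Hypothetical transport wrapping the app's stream and message routes.
interface SessionTransport {
  attachTail(sessionId: string): Promise<void>; // assumed to resolve once the stream is open
  sendMessage(sessionId: string, text: string): Promise<void>;
}

function createSender(transport: SessionTransport, sessionId: string) {
  let tail: Promise<void> | undefined; // one tail, shared across turns

  return async function send(text: string): Promise<void> {
    if (!tail) {
      tail = transport.attachTail(sessionId).catch((err) => {
        tail = undefined; // let the next send try to attach again
        throw err;
      });
    }
    await tail; // nothing is posted until the stream is listening
    await transport.sendMessage(sessionId, text);
  };
}
```

Caching the promise rather than a boolean means two quick sends wait on the same attach instead of opening two tails.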

### The approval gate is a stopped session, not a UI state
When bash needs approval the session emits `session.status_idle` with `stop_reason: { type: "requires_action", event_ids: [...] }` and *waits*. The buttons render because the reducer stamped `approval: { id }` onto the tool part from that event, not because a component set a flag. That's why reloading with the gate open works: the pending request is in the event log.
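
A rough sketch of that stamping step, assuming each tool part is keyed by the id of the `agent.tool_use` event that created it. `ToolPart` and `stampApprovals` are hypothetical names.

```typescript
type StatusIdle = {
  type: "session.status_idle";
  stop_reason: { type: string; event_ids?: string[] };
};

// Assumed part shape; covers only parts built from `agent.tool_use` events.
type ToolPart = { toolCallId: string; toolName: string; approval?: { id: string } };

// Hypothetical helper: derive the gate purely from the logged event.
function stampApprovals(parts: ToolPart[], idle: StatusIdle): ToolPart[] {
  if (idle.stop_reason.type !== "requires_action") return parts;
  const waiting = new Set(idle.stop_reason.event_ids ?? []);
  return parts.map((part) =>
    waiting.has(part.toolCallId) ? { ...part, approval: { id: part.toolCallId } } : part,
  );
}

const gatedParts = stampApprovals(
  [
    { toolCallId: "sevt_a", toolName: "bash" },
    { toolCallId: "sevt_b", toolName: "bash" },
  ],
  { type: "session.status_idle", stop_reason: { type: "requires_action", event_ids: ["sevt_b"] } },
);
```

Only `sevt_b` gets an `approval`, and replaying the same log after a reload produces the same result.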

### Never trust a conversation ID
The flip side of "the browser sends a session ID" is that the ID is client-controlled input. It becomes an API path parameter, and the server's Anthropic credentials can see every session in the workspace, including other agents' sessions. `ownedSession()` in `lib/owned-session.ts` is the gate every session-touching route goes through: the ID must look like an ID, and the session must resolve, belong to this quickstart's agent, carry the metadata tag, and not be archived. The file download route adds a second check: the file must belong to *that* session. If you fork this, keep both checks in the path of anything that takes an ID from a client.
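
The two checks can be sketched as follows. The ID pattern, the `SessionRecord` field names, and both function names are assumptions; `retrieve` stands in for whatever call looks a session up.

```typescript
// Assumed record shape; the real API object uses its own field names.
type SessionRecord = {
  id: string;
  agentId: string;
  metadata: Record<string, string>;
  archived: boolean;
};

// Assumed pattern: rejects slashes and dots so the ID can't alter the API path.
const ID_PATTERN = /^[A-Za-z0-9_]{1,128}$/;

// Hypothetical gate: returns null on any failure so callers can't tell which check failed.
async function loadOwnedSession(
  rawId: string,
  agentId: string,
  retrieve: (id: string) => Promise<SessionRecord>,
): Promise<SessionRecord | null> {
  if (!ID_PATTERN.test(rawId)) return null; // checked before any API call
  const session = await retrieve(rawId).catch(() => null);
  if (!session) return null;
  if (session.agentId !== agentId) return null;
  if (session.metadata.quickstart !== "assistant-ui") return null;
  return session.archived ? null : session;
}

// Second check for downloads: the file must be in this session's file set.
function fileBelongsToSession(fileId: string, sessionFileIds: string[]): boolean {
  return sessionFileIds.includes(fileId);
}
```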

---

## Gotchas

### Token previews are gated per org
`event_deltas` streaming is part of the 2026-07-01 Managed Agents update and rolls out per organization. Until it is enabled for your org, the parameter is silently ignored: no `event_start` arrives and replies land whole. That is not a bug; the same code path handles both cases. Confirm which behavior you have before "fixing" streaming.
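
A sketch of how one code path can cover both cases: previews and the final event share an id, and the final event replaces the preview. `applyItem` is a helper written for this sketch.

```typescript
// Trimmed stream items.
type TextBlock = { type: "text"; text: string };
type StreamItem =
  | { type: "event_start"; event: { type: "agent.message"; id: string } }
  | { type: "event_delta"; event_id: string; delta: { type: "content_delta"; index: number; content: TextBlock } }
  | { type: "agent.message"; id: string; content: TextBlock[] };

type TextById = Record<string, string>;

// Hypothetical reducer step for reply text.
function applyItem(texts: TextById, item: StreamItem): TextById {
  switch (item.type) {
    case "event_start":
      return { ...texts, [item.event.id]: "" };
    case "event_delta":
      return { ...texts, [item.event_id]: (texts[item.event_id] ?? "") + item.delta.content.text };
    case "agent.message":
      return { ...texts, [item.id]: item.content.map((c) => c.text).join("") }; // replace, never append
  }
}

const finalItem: StreamItem = { type: "agent.message", id: "sevt_1", content: [{ type: "text", text: "Hello" }] };
const previewItems: StreamItem[] = [
  { type: "event_start", event: { type: "agent.message", id: "sevt_1" } },
  { type: "event_delta", event_id: "sevt_1", delta: { type: "content_delta", index: 0, content: { type: "text", text: "Hel" } } },
  { type: "event_delta", event_id: "sevt_1", delta: { type: "content_delta", index: 0, content: { type: "text", text: "lo" } } },
];

const withPreviews = [...previewItems, finalItem].reduce<TextById>(applyItem, {});
const withoutPreviews = [finalItem].reduce<TextById>(applyItem, {});
```

Both folds settle on the same text; appending the final event instead of replacing would duplicate it whenever previews are on.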

### `agent.thinking` has no text
It's a start-of-work signal, not the reasoning content. The reducer renders an empty reasoning part on purpose. Don't wire a component that displays `thinking.text`; there isn't one.

### Batch confirmations, and the id is the *event* id
`tool_use_id` in `user.tool_confirmation` is the `sevt_...` id of the `agent.tool_use` event, taken from `stop_reason.event_ids`. If several tools block at once, answer them in **one** `events.send`; the controller debounces clicks into a batch for exactly this reason, because a second racing send can be rejected with `400 no non-archived thread is waiting on tool_use_id`. If you hit that 400, refetch the latest `requires_action` and answer only what's still listed.
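
A minimal debounced batcher, plus the filter for the 400 recovery path. The `result` field and its values, the 50 ms window, and both function names are assumptions; `send` stands in for a single `events.send` call.

```typescript
// `result` and its values are assumed for illustration.
type Confirmation = {
  type: "user.tool_confirmation";
  tool_use_id: string; // the sevt_... id from stop_reason.event_ids
  result: "allow" | "deny";
};

// Hypothetical batcher: clicks inside the window go out in one send.
function createConfirmBatcher(send: (batch: Confirmation[]) => void, delayMs = 50) {
  const queued = new Map<string, Confirmation>(); // last click per tool wins
  let timer: ReturnType<typeof setTimeout> | undefined;

  function flush(): void {
    if (timer !== undefined) clearTimeout(timer);
    timer = undefined;
    if (queued.size === 0) return;
    const batch = Array.from(queued.values());
    queued.clear();
    send(batch);
  }

  function answer(toolUseId: string, result: Confirmation["result"]): void {
    queued.set(toolUseId, { type: "user.tool_confirmation", tool_use_id: toolUseId, result });
    if (timer !== undefined) clearTimeout(timer);
    timer = setTimeout(flush, delayMs); // restart the window on every click
  }

  return { answer, flush };
}

// After a 400: keep only answers still listed in the refetched requires_action.
function stillPending(batch: Confirmation[], eventIds: string[]): Confirmation[] {
  return batch.filter((c) => eventIds.includes(c.tool_use_id));
}
```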

### Custom tools take results, not confirmations
`show_chart` is answered with `user.custom_tool_result` keyed by `custom_tool_use_id`. Sending `user.tool_confirmation` for a custom tool id is a 400. The controller answers `show_chart` automatically the moment it renders; a tab closed mid-turn just means the answer goes out when the session is next opened.
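
The "answer on next open" behavior can be derived from the log alone, as in this sketch. The `agent.custom_tool_use` event name, the `content` payload, and `pendingChartResults` are assumptions.

```typescript
// Assumed log entries; only the fields used below are modeled.
type LoggedEvent =
  | { type: "agent.custom_tool_use"; id: string; name: string }
  | { type: "user.custom_tool_result"; custom_tool_use_id: string };

type CustomToolResult = {
  type: "user.custom_tool_result";
  custom_tool_use_id: string;
  content: { type: "text"; text: string }[]; // assumed payload shape
};

// Hypothetical sweep: one result per show_chart call that has no answer yet.
function pendingChartResults(log: LoggedEvent[]): CustomToolResult[] {
  const answered = new Set<string>();
  for (const e of log) {
    if (e.type === "user.custom_tool_result") answered.add(e.custom_tool_use_id);
  }
  const results: CustomToolResult[] = [];
  for (const e of log) {
    if (e.type === "agent.custom_tool_use" && e.name === "show_chart" && !answered.has(e.id)) {
      results.push({
        type: "user.custom_tool_result",
        custom_tool_use_id: e.id,
        content: [{ type: "text", text: "Chart rendered." }],
      });
    }
  }
  return results;
}
```

Once a result is in the log, its call drops out of the sweep, so it can run on every attach.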

### A long-parked approval can resume into a cold sandbox
The gate waits forever, but the sandbox underneath doesn't stay hot forever. Leave a `bash` approval sitting for several minutes and the first execution after Allow can come back as `Tool execution was interrupted by a crash. Please retry.` This is expected: the tool result carries the error, the agent says "let me retry that" and re-issues the command (a second, fresh gate), and the now-warm sandbox runs it. The UI renders the failed attempt in red above the retry, which is the honest transcript. Don't paper over it; in a demo, point it out as the recovery path working as intended.

### Stop abandons the response, not the turn
Closing the tab or navigating away only drops the SSE response; the agent keeps working server-side and the reply is waiting in history when you come back. The composer's stop button sends a real `user.interrupt`. Don't "fix" a slow turn by resending the message; you'll queue a duplicate.
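
A small sketch of the distinction, with hypothetical names throughout: `sendEvent` stands in for the app's route that forwards events to the session, and `signal` is what the stream request would be opened with.

```typescript
// Hypothetical controls for one open chat.
function createTurnControls(sendEvent: (e: { type: "user.interrupt" }) => void) {
  const tail = new AbortController();
  return {
    signal: tail.signal, // pass to the request that reads the SSE tail
    // Leaving the page: drops the response only; the session is never told.
    detach(): void {
      tail.abort();
    },
    // Stop button: tells the session to halt and keeps the tail open to see it happen.
    interrupt(): void {
      sendEvent({ type: "user.interrupt" });
    },
  };
}
```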

### Uploads mount under `/mnt/session/uploads/`
`mount_path` on `sessions.resources.add` is the absolute in-container path (its default is `/mnt/session/uploads/<file_id>`). The composer mounts an attachment at `/mnt/session/uploads/<file_id>/<name>`: the file id keeps repeat uploads of the same filename from colliding, and the basename keeps the path readable. The message tells the agent that exact path, so the mounted path and the announced path must always be the same string. Deliverables must be written to `/mnt/session/outputs/` to show up as download chips.
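
One way to keep the two strings from drifting is to compute the path once and derive both from it. `planAttachment`, the `upload` fallback name, and the note wording are hypothetical.

```typescript
// Hypothetical helper: one computed path feeds both the mount and the message.
function planAttachment(fileId: string, fileName: string) {
  const last = fileName.split(/[\\/]/).pop() ?? ""; // basename only
  const safeName = last === "" || last === "." || last === ".." ? "upload" : last;
  const mountPath = `/mnt/session/uploads/${fileId}/${safeName}`;
  return {
    mount_path: mountPath, // for sessions.resources.add
    note: `Attached file: ${mountPath}`, // assumed wording, appended to the message
  };
}

const plan = planAttachment("file_123", "sample_data/sales.csv");
// plan.mount_path is "/mnt/session/uploads/file_123/sales.csv"
```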

### `files.list({ scope_id })` may not be enabled everywhere
Listing a session's produced files by `scope_id` is newer than the rest of the API. `lib/managed-agents/session-files.ts` catches the failure and still returns the mounted uploads, and downloads of anything not in the session's file set stay refused. If download chips never appear after the agent writes a file, this is the first thing to check.
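
The fallback amounts to something like this sketch, where `listUploads` and `listOutputs` are hypothetical stand-ins for the mounted-resource lookup and the `scope_id` listing.

```typescript
// Assumed minimal file shape.
type SessionFile = { id: string; kind: "upload" | "output" };

// Hypothetical helper: a failed outputs listing shrinks the set instead of failing the request.
async function listSessionFiles(
  listUploads: () => Promise<SessionFile[]>,
  listOutputs: () => Promise<SessionFile[]>,
): Promise<SessionFile[]> {
  const uploads = await listUploads();
  try {
    return [...uploads, ...(await listOutputs())];
  } catch {
    return uploads; // scope_id listing unavailable: show uploads only
  }
}
```

Because the failure path returns fewer files rather than more, a download check built on this list fails closed.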

### Two servers on port 3000 split traffic silently
`next dev` will happily start next to a leftover server. If clicks seem to do nothing or the SSE tail never connects, check that `lsof -ti:3000 -sTCP:LISTEN` prints exactly one PID. `lsof -ti:3000 -sTCP:LISTEN | xargs kill` kills every listener on the port, including the one you meant to keep, so run `npm run dev` again afterwards. The `-sTCP:LISTEN` matters: without it, lsof also matches processes that merely have a connection to port 3000, such as your browser.

### Two known minor edge cases (they converge on their own)
Both were left in deliberately after review, since fixing them adds more complexity than it's worth:
- If a chat's very first history fetch fails while the live tail stays healthy, the transcript can sit empty behind an error banner until the next send (or a tail hiccup) retries the load. Sending a message always re-awaits the load first, so it self-heals.
- If two custom-tool calls are parked at once and *both* result POSTs fail, their retries can fall a beat out of step because they share one backoff timer. Each success or failure re-sweeps the pending set, so they converge; a hard stall only happens if one of them silently exhausts all its attempts first.

### The dev server binds localhost only
`npm run dev` passes `--hostname localhost`. There's no auth in this demo, so don't tunnel it to the public internet without adding real authentication and per-user session scoping (put a user id in session `metadata` and check it in `ownedSession()`).
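
A sketch of the per-user half, assuming the user id comes from a server-side authenticated session and never from the request body. The `userId` metadata key and both function names are hypothetical.

```typescript
type SessionMetadata = Record<string, string>;

// Hypothetical: stamp the owner when the session is created.
function metadataFor(authenticatedUserId: string): SessionMetadata {
  return { quickstart: "assistant-ui", userId: authenticatedUserId }; // key name is assumed
}

// Hypothetical extra condition for the ownership gate.
function belongsToUser(metadata: SessionMetadata, authenticatedUserId: string | undefined): boolean {
  if (!authenticatedUserId) return false; // an anonymous caller must never match an untagged session
  return metadata.userId === authenticatedUserId;
}
```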

---

## Setup checklist

1. **Node 22 or later**, and an Anthropic account with Managed Agents access. `node --version`.
2. **Install**: `npm install`. The `.npmrc` pins the public npm registry so a machine-wide mirror config doesn't get in the way of `@assistant-ui`.
3. **Auth**: either run `ant auth login` once (the SDK and the CLI share that login), or export `ANTHROPIC_API_KEY` in your shell and also put it in `.env` (`cp .env.example .env`) for the app. With an API key you need both, because `ant apply` does not read `.env`.
4. **Provision**: `ant apply agents environments` (the `ant` CLI, 1.30 or later). It creates one environment (cloud, pandas preinstalled) and one agent (opus, spreadsheet-analyst prompt, bash set to `always_ask`, the `show_chart` custom tool) and writes their IDs to `claude-lock.json`, which the app reads. Nothing to paste.
5. **Run**: `npm run dev`, open http://localhost:3000.
6. **Drive the golden turn**: first drag `sample_data/sales.csv` onto the composer, then click *Summarize the attached spreadsheet* and send. Expect a file card, then an Allow/Deny gate on the first `bash` command. Deny it once with a note to watch the agent adapt, then Allow the next.
7. **Try the chart**: *"Chart revenue by month."* Expect a `show_chart` card to render inline.
8. **Confirm persistence**: reload the page mid-conversation. History, the settled gates, and the sidebar title all come back.
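
For reference, step 4's handoff through `claude-lock.json` can be sketched like this. The resource keys match the ones queried under **Cleanup**; the rest of the file's layout, `readProvisionedIds`, and the error wording are assumptions.

```typescript
// Assumed layout: only `resources[<path>].id` is relied on.
type LockFile = { resources?: Record<string, { id?: string } | undefined> };

// Hypothetical reader; pass it the text of claude-lock.json.
function readProvisionedIds(lockJson: string) {
  const resources = (JSON.parse(lockJson) as LockFile).resources ?? {};
  const agentId = resources["./agents/spreadsheet-analyst.md"]?.id;
  const environmentId = resources["./environments/spreadsheet-analyst.yaml"]?.id;
  if (!agentId) throw new Error("No agent ID: run `ant apply agents environments`");
  if (!environmentId) throw new Error("No environment ID: run `ant apply agents environments`");
  return { agentId, environmentId };
}
```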

## Debugging a failed run

| Symptom | Likely cause |
|---|---|
| `No agent ID` on the first request | `ant apply agents environments` hasn't run in this directory, so there is no `claude-lock.json` beside `package.json` (or it stopped partway: run it again and read its output). |
| First call 404s | The org has no Managed Agents access, or the agent in `claude-lock.json` was archived. In the second case `ant apply` says so, and `--force` creates a replacement. |
| Sidebar empty though sessions exist | They aren't tagged `metadata.quickstart="assistant-ui"` (made by another quickstart or the Console). This is intended; `ownedSession()` filters them. |
| Message sent, nothing streams, no error | Streaming gate off: replies still arrive, whole. If nothing ever arrives, check the tail: DevTools → Network → `stream` should be a pending `text/event-stream`. |
| Allow does nothing | Two servers on the port, or the confirmation raced. Check `lsof -ti:3000 -sTCP:LISTEN`; look for a 400 on `/confirm` and re-open the chat to re-fold the current `requires_action`. |
| Gate reappears after clicking | The optimistic settle rolled back because `/confirm` failed. Read the response body; it names the real error. |
| `400 no non-archived thread is waiting on tool_use_id` | Confirmations sent one at a time and raced. They must be batched into a single `events.send`. |
| Chart never renders, session stuck idle | The `show_chart` result never went out (tab was closed). Re-open the chat; the controller answers pending custom tools on attach. |
| Upload succeeds but agent can't find the file | It's at `/mnt/session/uploads/<file_id>/<name>`; the message note carries the exact mounted path. |
| Download chips never appear | `files.list({scope_id})` not enabled on the org yet; uploads still show, outputs won't. |

## Cleanup

The agent and environment are durable and reused; keep them. To tear everything down:

```bash
# Archive both resources, reading their IDs from the lock file (requires jq)
ant beta:agents archive --agent-id "$(jq -r '.resources["./agents/spreadsheet-analyst.md"].id' claude-lock.json)"
ant beta:environments archive --environment-id "$(jq -r '.resources["./environments/spreadsheet-analyst.yaml"].id' claude-lock.json)"
rm claude-lock.json   # last, so the next `ant apply` creates fresh ones
```

Sessions are cheap; archive them from the sidebar, or leave them.
